<!-- Copyright 2026 Anthropic PBC -->
<!-- SPDX-License-Identifier: Apache-2.0 -->

# cwc-workshops

Materials from Anthropic-run **Code with Claude** workshops. This repository is not maintained and does not accept contributions.

## Workshops

- [`rightmodel/`](./rightmodel) (*Picking the Right Model*): use a Claude Code Skill to audit an LLM eval suite, then sweep it across models and inference parameters (extended thinking, effort) to find the configurations with the best quality per dollar and quality per second.
- [`agent-decomposition/`](./agent-decomposition) (*Compose Multi-Agent Systems with Skills and MCP*): decompose an inventory agent with a 400-line prompt into skills, code execution, and `callable_agents` on Claude Managed Agents, with evals to verify each step.
- [`how-we-claude-code/`](./how-we-claude-code) (*How We Claude Code*): a three-phase walkthrough of an AI-assisted product workflow. Go from interview to spec, explore four divergent designs as static HTML, and finish with a Vite + React app whose components emit a machine-readable DOM contract so an agent (or CI) can verify them at runtime.
- [`ship-your-first-managed-agent/`](./ship-your-first-managed-agent) (*Ship Your First Managed Agent*): a Streamlit on-call dashboard with three pages open and an offline SRE Agent panel. Claude Code fills in `agent.py` one part at a time while you make the judgment calls: first one agent with a runbook Skill and custom tools, then multiagent (an incident commander with an investigator thread per page), memory stores (team history plus the agent's own notebook), and file output (a postmortem PDF you download). Built to run with a whole room on one API key.
- [`agent-battle/`](./agent-battle) (*Agent Battle*): a 45-minute competition to configure a Claude Managed Agent (system prompt, skills, MCP servers, model) that drives a local game bot over MCP. Most diamonds wins, and fewest tokens breaks ties. A fast `--eval` decision-probe loop lets you test config changes in ~30s before committing to a 5-minute run.
- [`agents-that-remember/`](./agents-that-remember) (*Agents That Remember*): start with a Managed Agent that's visibly amnesiac across sessions, then layer in memory primitives one at a time: a memory store for cross-session persistence, then the Dreaming Service to consolidate past transcripts. "Goldfish to colleague" in 45 minutes.
- [`eval-driven-agent-development/`](./eval-driven-agent-development) (*Eval-Driven Agent Development*): iterate a PPTX-generating Managed Agent through six variants (naive → visual → typography → palette → density → QA-loop), scoring each against a 10-task suite with a two-layer grader (programmatic `.pptx` XML metrics + LLM-as-judge on rendered slides) so every prompt change is measured, not vibed.
- [`production-ready-agent/`](./production-ready-agent) (*Deal Desk*): a chat-first UI over a multi-agent M&A research team on Claude Managed Agents. A coordinator delegates to four parallel research sub-agents, reads prior-deal lessons from a memory store, reaches Linear via MCP, and emits a graded investment thesis while the UI streams every event and gated tool call.
- [`research-desk/`](./research-desk) (*The Research Desk*): build an SEC-filings research desk on Claude Managed Agents behind a self-hosted Next.js console. Say hello to a bare agent you wire up yourself, then promote that same agent (versioned update) into a head of research that dispatches one analyst session per ticker through a custom tool your server fulfills. The desk also includes sub-agent specialists, an edgartools Skill, outcome-graded scorecards, a shared memory store, and a weekly memo deployment.
- [`building-blocks/`](./building-blocks) (*Building Blocks*): six short Python programs against the plain Messages API, one per Claude developer platform feature: code execution with the Files API, programmatic tool calling, tool search, the advisor tool, effort, and the memory tool with context editing. Each file has one line to change and run again, so you can follow along on a laptop.
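
Two of these workshops come down to a ranking rule: `rightmodel/` looks for the best quality per dollar and per second, and `agent-battle/` ranks by most diamonds with fewest tokens as the tiebreaker. Here is a minimal sketch of both rules, assuming each run has already been reduced to a few numbers. It is not code from either workshop: every class, function, and field name, the `min_quality` floor, and all sample values are hypothetical.

```python
from dataclasses import dataclass


@dataclass(frozen=True)
class SweepResult:
    """Hypothetical summary of one model/parameter configuration."""
    config: str
    quality: float  # eval score, assumed to be in [0, 1]
    dollars: float  # cost of running the suite, assumed > 0
    seconds: float  # wall-clock time for the suite, assumed > 0


@dataclass(frozen=True)
class BattleRun:
    """Hypothetical summary of one competition run."""
    team: str
    diamonds: int
    tokens: int


def best_per_dollar(results, min_quality=0.0):
    # min_quality is an assumed floor; max() raises ValueError if nothing clears it.
    eligible = [r for r in results if r.quality >= min_quality]
    return max(eligible, key=lambda r: r.quality / r.dollars)


def best_per_second(results, min_quality=0.0):
    # Same floor, but quality is divided by time instead of cost.
    eligible = [r for r in results if r.quality >= min_quality]
    return max(eligible, key=lambda r: r.quality / r.seconds)


def leaderboard(runs):
    # Negating diamonds sorts them descending; tokens sort ascending on ties.
    return sorted(runs, key=lambda r: (-r.diamonds, r.tokens))


# Made-up sample values, for illustration only.
sweep = [
    SweepResult("config-a", quality=0.90, dollars=3.0, seconds=60.0),
    SweepResult("config-b", quality=0.80, dollars=1.0, seconds=40.0),
    SweepResult("config-c", quality=0.70, dollars=2.0, seconds=20.0),
]
battle = [
    BattleRun("red", diamonds=5, tokens=9000),
    BattleRun("blue", diamonds=5, tokens=7000),
    BattleRun("green", diamonds=3, tokens=1000),
]

print(best_per_dollar(sweep).config)                    # config-b
print(best_per_second(sweep).config)                    # config-c
print(best_per_dollar(sweep, min_quality=0.85).config)  # config-a
print([r.team for r in leaderboard(battle)])            # ['blue', 'red', 'green']
```

A bare ratio can favor a cheap or fast configuration that scores poorly, which is why the sketch filters on a quality floor before dividing.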

## License

Apache License 2.0. See [LICENSE](./LICENSE).
